---
name: slack-gif-creator
description: Knowledge and utilities for creating animated GIFs optimized for Slack. Provides constraints, validation tools, and animation concepts. Use when users request animated GIFs for Slack like "make me a GIF of X doing Y for Slack."
license: Complete terms in LICENSE.txt
---

# Slack GIF Creator

A toolkit providing utilities and knowledge for creating animated GIFs optimized for Slack.

## Slack Requirements

**Dimensions:**
- Emoji GIFs: 128x128 pixels (recommended)
- Message GIFs: 480x480 pixels

**Parameters:**
- FPS: 10-30 (lower = smaller file size)
- Colors: 48-128 (fewer = smaller file size)
- Duration: Keep under 3 seconds for emoji GIFs
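
FPS and duration together fix the number of frames to draw. A minimal sketch of that arithmetic, where `frame_count` and `fits_emoji_duration` are hypothetical helpers rather than part of this skill:

```python
MAX_EMOJI_SECONDS = 3  # Emoji GIFs should stay under this duration


def frame_count(fps, duration_s):
    """Hypothetical helper: frames needed to fill `duration_s` seconds at `fps`."""
    return round(fps * duration_s)


def fits_emoji_duration(num_frames, fps):
    """Hypothetical helper: True if playback is shorter than the emoji limit."""
    return num_frames / fps < MAX_EMOJI_SECONDS


num_frames = frame_count(fps=10, duration_s=1.2)  # 12 frames
```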

## Core Workflow

```python
from core.gif_builder import GIFBuilder
from PIL import Image, ImageDraw

# 1. Create builder
builder = GIFBuilder(width=128, height=128, fps=10)

# 2. Generate frames
for i in range(12):
    frame = Image.new('RGB', (128, 128), (240, 248, 255))
    draw = ImageDraw.Draw(frame)

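    # Draw your animation using PIL primitives
    # (circles, polygons, lines, etc.), e.g. a circle moving left to right
    x = 20 + i * 8
    draw.ellipse([x - 15, 49, x + 15, 79], fill=(255, 140, 0))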

    builder.add_frame(frame)

# 3. Save with optimization
builder.save('output.gif', num_colors=48, optimize_for_emoji=True)
```

## Drawing Graphics

### Working with User-Uploaded Images
If a user uploads an image, consider whether they want to:
- **Use it directly** (e.g., "animate this", "split this into frames")
- **Use it as inspiration** (e.g., "make something like this")

Load and work with images using PIL:
```python
from PIL import Image

uploaded = Image.open('file.png')
# Use directly, or just as reference for colors/style
```
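
When the upload is used directly, it usually has to be fitted to the target size first. One possible sketch, assuming a white background and the hypothetical helpers `fit_to_frame` and `split_frames` (not part of this skill):

```python
from PIL import Image, ImageSequence


def fit_to_frame(image, size=(128, 128), background=(255, 255, 255)):
    """Hypothetical helper: shrink `image` to fit `size`, centered on a solid frame."""
    sprite = image.convert('RGBA')  # Returns a copy, so the upload is untouched
    sprite.thumbnail(size)          # In place; keeps aspect ratio, never enlarges
    frame = Image.new('RGB', size, background)  # Background color is an assumption
    offset = ((size[0] - sprite.width) // 2, (size[1] - sprite.height) // 2)
    frame.paste(sprite, offset, sprite)  # The sprite's alpha channel is the mask
    return frame


def split_frames(image, size=(128, 128)):
    """Hypothetical helper: one fitted frame per frame of a (possibly animated) image."""
    return [fit_to_frame(f, size) for f in ImageSequence.Iterator(image)]
```

A still image yields a one-item list, so the same call handles both static and animated uploads.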

### Drawing from Scratch
When drawing graphics from scratch, use PIL ImageDraw primitives:

```python
from PIL import ImageDraw

draw = ImageDraw.Draw(frame)

# Circles/ovals
draw.ellipse([x1, y1, x2, y2], fill=(r, g, b), outline=(r, g, b), width=3)

# Stars, triangles, any polygon
points = [(x1, y1), (x2, y2), (x3, y3), ...]
draw.polygon(points, fill=(r, g, b), outline=(r, g, b), width=3)

# Lines
draw.line([(x1, y1), (x2, y2)], fill=(r, g, b), width=5)

# Rectangles
draw.rectangle([x1, y1, x2, y2], fill=(r, g, b), outline=(r, g, b), width=3)
```

**Don't:** Use emoji fonts (unreliable across platforms) or assume pre-packaged graphics exist in this skill.

### Making Graphics Look Good

Graphics should look polished and creative, not basic. Here's how:

**Use thicker lines** - Always set `width=2` or higher for outlines and lines. Thin lines (`width=1`) look choppy and amateurish.

**Add visual depth**:
- Use gradients for backgrounds (`create_gradient_background`)
- Layer multiple shapes for complexity (e.g., a star with a smaller star inside)

**Make shapes more interesting**:
- Don't just draw a plain circle - add highlights, rings, or patterns
- Stars can have glows (draw larger, semi-transparent versions behind)
- Combine multiple shapes (stars + sparkles, circles + rings)
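
A glowing, layered star could be sketched as follows. The `star_points` helper, colors, radii, and alpha values are illustrative assumptions:

```python
import math

from PIL import Image, ImageDraw


def star_points(cx, cy, radius, inner_ratio=0.4):
    """Hypothetical helper: the 10 vertices of a 5-pointed star, top point first."""
    points = []
    for k in range(10):
        r = radius if k % 2 == 0 else radius * inner_ratio  # Alternate outer/inner
        angle = -math.pi / 2 + k * math.pi / 5
        points.append((cx + r * math.cos(angle), cy + r * math.sin(angle)))
    return points


frame = Image.new('RGB', (128, 128), (20, 20, 60))
draw = ImageDraw.Draw(frame, 'RGBA')  # 'RGBA' mode blends fills into the RGB frame

# Glow: larger, semi-transparent stars drawn first (assumed radii and alphas)
for radius, alpha in [(60, 40), (52, 80)]:
    draw.polygon(star_points(64, 64, radius), fill=(255, 220, 80, alpha))

# Opaque main star, then a smaller, lighter star inside it
draw.polygon(star_points(64, 64, 44), fill=(255, 200, 0, 255))
draw.polygon(star_points(64, 64, 20), fill=(255, 245, 200, 255))
```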

**Pay attention to colors**:
- Use vibrant, complementary colors
- Add contrast (dark outlines on light shapes, light outlines on dark shapes)
- Consider the overall composition

**For complex shapes** (hearts, snowflakes, etc.):
- Use combinations of polygons and ellipses
- Calculate points carefully for symmetry
- Add details (a heart can have a highlight curve, snowflakes have intricate branches)
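
One way to get symmetry for free is to compute the vertices from a symmetric formula. This sketch uses a common parametric heart curve as a single polygon instead of combining shapes; `heart_points`, the scale, and the colors are assumptions:

```python
import math

from PIL import Image, ImageDraw


def heart_points(cx, cy, scale, steps=60):
    """Hypothetical helper: vertices of a parametric heart, mirrored about x = cx."""
    points = []
    for k in range(steps):
        t = 2 * math.pi * k / steps
        x = 16 * math.sin(t) ** 3
        y = 13 * math.cos(t) - 5 * math.cos(2 * t) - 2 * math.cos(3 * t) - math.cos(4 * t)
        points.append((cx + scale * x, cy - scale * y))  # Image y grows downward
    return points


frame = Image.new('RGB', (128, 128), (255, 240, 245))
draw = ImageDraw.Draw(frame)

points = heart_points(64, 60, scale=3.2)  # Assumed center and scale
draw.polygon(points, fill=(220, 30, 70))
draw.line(points + [points[0]], fill=(120, 0, 30), width=3, joint='curve')  # Outline
draw.arc([24, 34, 54, 64], 180, 270, fill=(255, 190, 200), width=4)  # Highlight curve
```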

Be creative and detailed! A good Slack GIF should look polished, not like placeholder graphics.

## Available Utilities

### GIFBuilder (`core.gif_builder`)
Assembles frames and optimizes for Slack:
```python
from core.gif_builder import GIFBuilder

builder = GIFBuilder(width=128, height=128, fps=10)
builder.add_frame(frame)    # Add one PIL Image
builder.add_frames(frames)  # Add a list of PIL Images
builder.save('out.gif', num_colors=48, optimize_for_emoji=True, remove_duplicates=True)
```

### Validators (`core.validators`)
Check whether a GIF meets Slack's requirements:
```python
from core.validators import validate_gif, is_slack_ready

# Detailed validation
passes, info = validate_gif('my.gif', is_emoji=True, verbose=True)

# Quick check
if is_slack_ready('my.gif'):
    print("Ready!")
```

### Easing Functions (`core.easing`)
Smooth motion instead of linear:
```python
from core.easing import interpolate

num_frames = 12
for i in range(num_frames):
    # Progress from 0.0 (first frame) to 1.0 (last frame)
    t = i / (num_frames - 1)

    # Apply easing
    y = interpolate(start=0, end=400, t=t, easing='ease_out')

# Available: linear, ease_in, ease_out, ease_in_out,
#           bounce_out, elastic_out, back_out
```
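
Conceptually, easing reshapes `t` before interpolating between the endpoints. A standalone sketch, assuming a quadratic ease-out; `ease_out_quad` and `lerp_eased` are hypothetical, and the curves in `core.easing` may differ:

```python
def ease_out_quad(t):
    """Assumed curve: fast at the start, slowing to a stop at t = 1."""
    return 1 - (1 - t) ** 2


def lerp_eased(start, end, t, ease):
    """Hypothetical helper: interpolate from `start` to `end` using eased progress."""
    return start + (end - start) * ease(t)


positions = [lerp_eased(0, 400, i / 4, ease_out_quad) for i in range(5)]
# [0.0, 175.0, 300.0, 375.0, 400.0]
```

The steps shrink from 175 to 25, which reads as deceleration on screen.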

### Frame Helpers (`core.frame_composer`)
Convenience functions for common needs:
```python
from core.frame_composer import (
    create_blank_frame,          # Solid color background
    create_gradient_background,  # Vertical gradient
    draw_circle,                 # Helper for circles
    draw_text,                   # Simple text rendering
    draw_star,                   # 5-pointed star
)
```

## Animation Concepts

### Shake/Vibrate
Offset object position with oscillation:
- Drive `math.sin()` or `math.cos()` with the frame index
- Add small random variations for a natural feel
- Apply to x and/or y position
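
A minimal sketch of a horizontal shake with jitter, where `shake_offset` is a hypothetical helper and the amplitude, cycle count, and jitter are assumed values:

```python
import math
import random


def shake_offset(i, num_frames, rng, amplitude=6, cycles=3, jitter=1.0):
    """Hypothetical helper: (dx, dy) pixel offset to add to the object in frame `i`."""
    phase = 2 * math.pi * cycles * i / num_frames  # Whole cycles, so the sine loops
    dx = amplitude * math.sin(phase) + rng.uniform(-jitter, jitter)
    dy = rng.uniform(-jitter, jitter)  # Vertical motion is jitter only
    return round(dx), round(dy)


rng = random.Random(0)  # Seeded so reruns produce the same GIF
offsets = [shake_offset(i, 12, rng) for i in range(12)]
```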

### Pulse/Heartbeat
Scale object size rhythmically:
- Use `math.sin(t * frequency * 2 * math.pi)` for a smooth pulse (`t` runs from 0 to 1, `frequency` is pulses per loop)
- For a heartbeat: fit two quick pulses into part of the loop, then hold the base size for the rest
- Scale between 0.8 and 1.2 of base size
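
Both rhythms can be sketched as scale functions. `pulse_scale` and `heartbeat_scale` are hypothetical, and packing the two beats into the first half of the loop is an assumption:

```python
import math


def pulse_scale(t, frequency=1):
    """Hypothetical helper: smooth pulse between 0.8 and 1.2 of base size."""
    return 1.0 + 0.2 * math.sin(t * frequency * 2 * math.pi)


def heartbeat_scale(t):
    """Hypothetical helper: two beats up to 1.2 while t < 0.5, then a pause at 1.0."""
    if t < 0.5:  # Assumed split between beats and pause
        return 1.0 + 0.2 * abs(math.sin(4 * math.pi * t))
    return 1.0


num_frames, base_radius = 16, 40
radii = [base_radius * heartbeat_scale(i / num_frames) for i in range(num_frames)]
```

Dividing by `num_frames` (not `num_frames - 1`) keeps the last frame from repeating the first, so the loop does not stutter.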

### Bounce
Object falls and bounces:
- Use `interpolate()` with `easing='bounce_out'` for the landing
- Use `easing='ease_in'` for the fall (accelerating)
- Or simulate gravity: increase y velocity each frame, then reverse and damp it at the floor
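
The gravity approach might look like this sketch. `simulate_bounce` is a hypothetical helper, and the gravity, floor, and restitution (fraction of speed kept per bounce) values are assumptions:

```python
def simulate_bounce(num_frames, start_y=10.0, floor_y=100.0, gravity=2.0, restitution=0.6):
    """Hypothetical helper: y position per frame (y grows downward, units are pixels)."""
    y, vy = start_y, 0.0
    positions = []
    for _ in range(num_frames):
        positions.append(y)
        vy += gravity  # Accelerate downward
        y += vy
        if y >= floor_y:            # Hit the floor
            y = floor_y
            vy = -vy * restitution  # Reverse direction and lose some speed
    return positions


ys = simulate_bounce(24)
```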

### Spin/Rotate
Rotate object around center:
- PIL: `image.rotate(angle, resample=Image.BICUBIC)` (`angle` is in degrees, counterclockwise)
- For wobble: use sine wave for angle instead of linear
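
A rough sketch of both motions, assuming the object sits on its own transparent, frame-sized layer so the background stays still. The helper names, the 15-degree wobble, and the bar-shaped sprite are hypothetical:

```python
import math

from PIL import Image, ImageDraw


def spin_angle(i, num_frames):
    """Hypothetical helper: one full turn per loop (negative = clockwise in PIL)."""
    return -360 * i / num_frames


def wobble_angle(i, num_frames, max_angle=15):
    """Hypothetical helper: rock back and forth once per loop."""
    return max_angle * math.sin(2 * math.pi * i / num_frames)


def rotated_frame(sprite, angle, background=(240, 248, 255)):
    """Hypothetical helper: rotate an RGBA sprite about its center onto a solid frame."""
    rotated = sprite.rotate(angle, resample=Image.BICUBIC)
    frame = Image.new('RGB', sprite.size, background)
    frame.paste(rotated, (0, 0), rotated)  # Alpha channel acts as the mask
    return frame


sprite = Image.new('RGBA', (128, 128), (0, 0, 0, 0))
ImageDraw.Draw(sprite).rectangle([54, 14, 74, 64], fill=(255, 80, 80, 255))
frames = [rotated_frame(sprite, spin_angle(i, 12)) for i in range(12)]
```

Rotating the original sprite each frame, rather than the previous result, avoids accumulating resampling blur.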

### Fade In/Out
Gradually appear or disappear:
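- Create an RGBA image, adjust its alpha channel (0-255), and composite it onto the background (GIF has no partial transparency)
- Or use `Image.blend(image1, image2, alpha)` on two images of the same size and mode
- Fade in: blend alpha from 0 to 1
- Fade out: blend alpha from 1 to 0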
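
A minimal sketch of the `Image.blend` route, assuming a hypothetical `fade_in_frames` helper and an orange circle on black as the subject:

```python
from PIL import Image, ImageDraw


def fade_in_frames(background, subject, num_frames):
    """Hypothetical helper: cross-fade from `background` (alpha 0) to `subject` (alpha 1)."""
    return [
        Image.blend(background, subject, i / (num_frames - 1))
        for i in range(num_frames)
    ]


background = Image.new('RGB', (128, 128), (0, 0, 0))
subject = background.copy()  # Same size and mode, as blend() requires
ImageDraw.Draw(subject).ellipse([34, 34, 94, 94], fill=(200, 100, 0))

fade_in = fade_in_frames(background, subject, 5)
fade_out = fade_in[::-1]  # Reversing the order gives the fade out
```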

### Slide
Move object from off-screen to position:
- Start position: outside frame bounds
- End position: target location
- Use `interpolate()` with `easing='ease_out'` for smooth stop
- For overshoot: use `easing='back_out'`
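
To show the overshoot without importing `core.easing`, this sketch swaps in a commonly used cubic "back out" curve. `back_out_curve`, its constant, and the 32-pixel sprite are assumptions, and the skill's own `back_out` may differ:

```python
def back_out_curve(t, overshoot=1.70158):
    """Assumed stand-in curve: passes 1.0, then settles back to it at t = 1."""
    u = t - 1
    return 1 + (overshoot + 1) * u ** 3 + overshoot * u ** 2


frame_width, sprite_width, num_frames = 128, 32, 10
start_x = -sprite_width                    # Fully off the left edge
end_x = (frame_width - sprite_width) // 2  # Horizontally centered

xs = [
    round(start_x + (end_x - start_x) * back_out_curve(i / (num_frames - 1)))
    for i in range(num_frames)
]
```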

### Zoom
Scale and position for zoom effect:
- Zoom in: scale from 0.1 to 2.0, cropping to the center once the image outgrows the frame
- Zoom out: scale from 2.0 to 1.0
- For drama, approximate motion blur with a PIL filter such as `ImageFilter.GaussianBlur`
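
A possible zoom-in sketch, assuming an RGB source image the size of the frame and a hypothetical `zoom_frame` helper:

```python
from PIL import Image


def zoom_frame(image, scale, background=(255, 255, 255)):
    """Hypothetical helper: resize an RGB image by `scale` and center it in its own size."""
    w, h = image.size
    new_size = (max(1, round(w * scale)), max(1, round(h * scale)))
    scaled = image.resize(new_size, resample=Image.LANCZOS)
    frame = Image.new('RGB', (w, h), background)
    # Offsets go negative when scale > 1, and paste() clips to the frame (center crop)
    frame.paste(scaled, ((w - scaled.width) // 2, (h - scaled.height) // 2))
    return frame


source = Image.new('RGB', (128, 128), (0, 0, 255))  # Placeholder for real artwork
num_frames = 10
frames = [zoom_frame(source, 0.1 + 1.9 * i / (num_frames - 1)) for i in range(num_frames)]
```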

### Explode/Particle Burst
Create particles radiating outward:
- Generate particles with random angles and velocities
- Update each particle: `x += vx`, `y += vy`
- Add gravity: `vy += gravity_constant`
- Fade out particles over time (reduce alpha)
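
These steps can be sketched as below. The helper names, particle count, speed range, gravity, and colors are all illustrative assumptions:

```python
import math
import random

from PIL import Image, ImageDraw


def spawn_particles(count, cx, cy, rng):
    """Hypothetical helper: particles at (cx, cy) with random direction and speed."""
    particles = []
    for _ in range(count):
        angle, speed = rng.uniform(0, 2 * math.pi), rng.uniform(2, 6)
        particles.append({'x': cx, 'y': cy,
                          'vx': speed * math.cos(angle), 'vy': speed * math.sin(angle)})
    return particles


def step(p, gravity=0.3):
    """Hypothetical helper: advance one particle by one frame."""
    p['x'] += p['vx']
    p['y'] += p['vy']
    p['vy'] += gravity


num_frames = 15
particles = spawn_particles(24, 64, 64, random.Random(1))
frames = []
for i in range(num_frames):
    frame = Image.new('RGB', (128, 128), (10, 10, 30))
    draw = ImageDraw.Draw(frame, 'RGBA')       # Blend translucent fills into the frame
    alpha = round(255 * (1 - i / num_frames))  # Linear fade over the animation
    for p in particles:
        draw.ellipse([p['x'] - 3, p['y'] - 3, p['x'] + 3, p['y'] + 3],
                     fill=(255, 180, 40, alpha))
        step(p)
    frames.append(frame)
```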

## Optimization Strategies

Only when asked to reduce the file size, apply a few of these methods:

1. **Fewer frames** - Lower FPS (10 instead of 20) or shorter duration
2. **Fewer colors** - `num_colors=48` instead of 128
3. **Smaller dimensions** - 128x128 instead of 480x480
4. **Remove duplicates** - `remove_duplicates=True` in `save()`
5. **Emoji mode** - `optimize_for_emoji=True` auto-optimizes

```python
# Maximum optimization for emoji
builder.save(
    'emoji.gif',
    num_colors=48,
    optimize_for_emoji=True,
    remove_duplicates=True
)
```

## Philosophy

This skill provides:
- **Knowledge**: Slack's requirements and animation concepts
- **Utilities**: GIFBuilder, validators, easing functions
- **Flexibility**: Create the animation logic using PIL primitives

It does NOT provide:
- Rigid animation templates or pre-made animation functions
- Emoji font rendering (unreliable across platforms)
- A library of pre-packaged graphics

**Note on user uploads**: If a user uploads an image, load and edit it with PIL. Decide from their request whether they want it used directly or only as inspiration.

Be creative! Combine concepts (bouncing + rotating, pulsing + sliding, etc.) and use PIL's full capabilities.
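
Combining concepts mostly means computing several properties from the same `t`. A small pulsing + sliding sketch, with an inline quadratic ease-out standing in for `interpolate()` and assumed sizes and colors:

```python
import math

from PIL import Image, ImageDraw

num_frames = 12
start_x, end_x, base_radius = -24, 64, 20  # Assumed: off-screen left to center
frames = []
for i in range(num_frames):
    t = i / (num_frames - 1)
    x = start_x + (end_x - start_x) * (1 - (1 - t) ** 2)          # Slide, easing out
    r = base_radius * (1 + 0.2 * math.sin(t * 2 * 2 * math.pi))  # Two pulses
    frame = Image.new('RGB', (128, 128), (240, 248, 255))
    ImageDraw.Draw(frame).ellipse(
        [x - r, 64 - r, x + r, 64 + r], fill=(90, 60, 220), outline=(30, 20, 90), width=3
    )
    frames.append(frame)
```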

## Dependencies

```bash
pip install pillow imageio numpy
```
